---
title: Trigger a routine through the API
url: https://platform.claude.com/docs/en/api/claude-code/routines-fire
description: Start a Claude Code routine session on demand by sending an authenticated POST request.
---

<Warning>
  This is an experimental API. Request and response shapes, rate limits, and token semantics might change.
</Warning>

[Claude Code](https://code.claude.com/docs) is Anthropic’s agentic coding tool. [Claude Code on the web](https://code.claude.com/docs/en/claude-code-on-the-web) runs Claude Code sessions on Anthropic-managed cloud infrastructure at claude.ai/code. A [routine](https://code.claude.com/docs/en/routines) is a saved configuration there: a prompt, one or more repositories, and connectors, packaged so it can run unattended on a schedule, in response to GitHub events, or when called over HTTP.

This endpoint is the HTTP entry point. A POST request to it starts a new run of an existing routine and returns the resulting session ID and URL. Typical callers are alerting systems, CI pipelines, and internal tools that need to start a Claude Code session programmatically.

Calling this endpoint requires a claude.ai account on a Pro, Max, Ultra, Team, or Enterprise plan with [Claude Code on the web](https://code.claude.com/docs/en/claude-code-on-the-web) enabled. Authenticate with a per-routine bearer token created in the Claude Code web UI, not with Claude Platform credentials.

## Differences from the Claude Platform

The routine fire endpoint belongs to the Claude Code product surface, which differs from the Claude Platform APIs and SDKs in a few ways:

| Aspect | This endpoint | Claude Platform APIs |
| ----- | ----- | ----- |
| Authentication | `Authorization: Bearer` with a per-routine token (`sk-ant-oat01-...`) created at [claude.ai/code/routines](https://claude.ai/code/routines) | [Access token or Developer API key](https://platform.claude.com/docs/en/manage-claude/authentication), sent as `Authorization: Bearer` |
| Token scope | One routine only; no read access | Workspace or organization |
| SDK support | None | Available in all [client SDKs](https://platform.claude.com/docs/en/cli-sdks-libraries/overview) |
| Billing | Claude Code subscription usage on claude.ai | Claude Platform usage |
| Path namespace | `/v1/claude_code/...` | `/v1/...` |
| Stability | Experimental | Stable or standard beta |

## Before you start

To call this endpoint, you need:

1. A routine created at [claude.ai/code/routines](https://claude.ai/code/routines).
2. A bearer token generated for that routine: open the routine for editing, click **Add another trigger** under **Select a trigger**, choose **API**, then click **Generate token** in the modal window. The token is shown once and cannot be retrieved later.

See [Add an API trigger](https://code.claude.com/docs/en/routines#add-an-api-trigger) in the Claude Code documentation for the full setup walkthrough.

## Trigger a routine

```http
POST https://api.anthropic.com/v1/claude_code/routines/{routine_id}/fire
```

The Claude Code web UI provides the full URL alongside the token when you add an API trigger, so most integrations store both as secrets and call the endpoint directly. The following examples show a shell call and a GitHub Actions step that triggers the routine on CI failure.

```bash cURL
curl -X POST "https://api.anthropic.com/v1/claude_code/routines/$ROUTINE_ID/fire" \
  -H "Authorization: Bearer $ROUTINE_TOKEN" \
  -H "anthropic-version: 2026-10-21" \
  -H "Content-Type: application/json" \
  -d '{"text": "Sentry alert SEN-4521 fired in prod. Stack trace attached."}'
```

```yaml GitHub Actions
- if: failure()
  env:
    ROUTINE_FIRE_URL: ${{ secrets.ROUTINE_FIRE_URL }}
    ROUTINE_FIRE_TOKEN: ${{ secrets.ROUTINE_FIRE_TOKEN }}
  run: |
    curl -X POST "$ROUTINE_FIRE_URL" \
      -H "Authorization: Bearer $ROUTINE_FIRE_TOKEN" \
      -H "anthropic-version: 2026-10-21" \
      -H "Content-Type: application/json" \
      -d "{\"text\": \"CI failed: $GITHUB_WORKFLOW run $GITHUB_RUN_ID on $GITHUB_REF\"}"
```

The request returns once the session is created. It does not stream session output or wait for the session to complete.
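
From application code, the same call might look like the following minimal sketch, which uses only the Python standard library. It reads the URL and token from the same variable names as the GitHub Actions step. The helper names `build_fire_request` and `fire_routine` and the 30-second timeout are illustrative, not part of the API.

```python
import json
import os
import urllib.request


def build_fire_request(fire_url: str, token: str, text: str) -> urllib.request.Request:
    """Hypothetical helper: build the POST request that fires a routine."""
    return urllib.request.Request(
        fire_url,
        data=json.dumps({"text": text}).encode("utf-8"),
        headers={
            "Authorization": f"Bearer {token}",
            "anthropic-version": "2026-10-21",
            "Content-Type": "application/json",
        },
        method="POST",
    )


def fire_routine(text: str) -> dict:
    """Hypothetical helper: send the request and return the decoded JSON response."""
    request = build_fire_request(
        os.environ["ROUTINE_FIRE_URL"], os.environ["ROUTINE_FIRE_TOKEN"], text
    )
    # urlopen raises urllib.error.HTTPError for 4xx and 5xx responses.
    with urllib.request.urlopen(request, timeout=30) as response:
        return json.load(response)
```

Keeping request construction separate from sending lets you test the headers and body without starting a real session.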

### Headers

| Name | Required | Description |
| ----- | ----- | ----- |
| `Authorization` | Yes | `Bearer <token>`. The per-routine token created in the Claude Code web UI, prefixed `sk-ant-oat01-`. |
| `anthropic-version` | Yes | The [API version](https://platform.claude.com/docs/en/api/versioning), such as `2026-10-21`. The endpoint accepts every version from `2023-06-01` on and behaves the same in each. |
| `Content-Type` | When body is present | `application/json`. |

The `anthropic-beta: experimental-cc-routine-2026-04-01` header is optional; the endpoint accepts requests with or without it.

### Path parameters

| Name | Type | Description |
| ----- | ----- | ----- |
| `routine_id` | string | The routine’s identifier. Despite the parameter name, the value is prefixed `trig_` rather than `routine_`. Included in the URL the modal window shows when you add an API trigger. |
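
If you store the ID rather than the full URL, a prefix check can catch a misconfigured value before the request is sent. This sketch checks only the `trig_` prefix, because the rest of the ID format is not specified here. The function name `fire_url` is hypothetical.

```python
from urllib.parse import quote


def fire_url(routine_id: str) -> str:
    """Hypothetical helper: build the fire URL for a routine ID."""
    # Only the prefix is validated; the rest of the ID is treated as opaque.
    if not routine_id.startswith("trig_"):
        raise ValueError(f"expected an ID prefixed 'trig_', got {routine_id!r}")
    # Percent-encode the ID so it always stays a single path segment.
    segment = quote(routine_id, safe="")
    return f"https://api.anthropic.com/v1/claude_code/routines/{segment}/fire"
```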

### Request body

| Field | Type | Required | Description |
| ----- | ----- | ----- | ----- |
| `text` | string | No | Initial context for this run, such as an alert body, a failing log line, or a git diff. The value is freeform text and is not parsed; if you send JSON or another structured payload, the routine receives it as a literal string. Passed to the routine alongside its saved prompt. Maximum 65,536 characters. |

The body is optional. Unknown fields in the body are ignored.
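
Logs and diffs can exceed the length limit, and alert payloads are often structured. One way to handle both is sketched below: serialize structured input to a string, then trim it to fit. The name `build_body` and the truncation marker are hypothetical.

```python
import json

MAX_TEXT_CHARS = 65_536
TRUNCATION_MARKER = "\n[truncated]"  # Hypothetical marker; any short note works.


def build_body(context: object) -> bytes:
    """Hypothetical helper: encode run context as a request body."""
    # `text` must be a string, so structured payloads are serialized first.
    text = context if isinstance(context, str) else json.dumps(context)
    if len(text) > MAX_TEXT_CHARS:
        # Keep the start of the text and leave room for the marker.
        text = text[: MAX_TEXT_CHARS - len(TRUNCATION_MARKER)] + TRUNCATION_MARKER
    return json.dumps({"text": text}).encode("utf-8")
```

For build logs, where the failure usually appears last, keeping the end of the text may be more useful than keeping the start.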

### Response

A successful request returns `200 OK` with the new session details:

```json
{
  "type": "routine_fire",
  "claude_code_session_id": "session_01HJKLMNOPQRSTUVWXYZ",
  "claude_code_session_url": "https://claude.ai/code/session_01HJKLMNOPQRSTUVWXYZ"
}
```

| Field | Type | Description |
| ----- | ----- | ----- |
| `type` | string | Always `routine_fire`. |
| `claude_code_session_id` | string | The ID of the Claude Code session created for this run. |
| `claude_code_session_url` | string | A link to the session on claude.ai. Open it in a browser to watch the run, review changes, or continue the conversation. |
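
A caller typically extracts the session ID and URL to log them or post them where a person can follow the link. The sketch below reads only the three fields in the table. The names `FiredSession` and `parse_fire_response` are hypothetical.

```python
import json
from dataclasses import dataclass


@dataclass(frozen=True)
class FiredSession:
    """Hypothetical container for the session details."""
    session_id: str
    session_url: str


def parse_fire_response(body: str) -> FiredSession:
    """Hypothetical helper: decode the body of a 200 OK response."""
    payload = json.loads(body)
    # Reject anything that is not a fire result, such as an error envelope.
    if payload.get("type") != "routine_fire":
        raise ValueError(f"unexpected response type: {payload.get('type')!r}")
    # Read fields by name so that any additional fields are ignored.
    return FiredSession(
        session_id=payload["claude_code_session_id"],
        session_url=payload["claude_code_session_url"],
    )
```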

### Errors

Errors use the standard Anthropic [error envelope](https://platform.claude.com/docs/en/api/errors):

```json
{
  "type": "error",
  "error": {
    "type": "not_found_error",
    "message": "<string>"
  }
}
```

| HTTP status | Error type | Cause |
| ----- | ----- | ----- |
| 400 | `invalid_request_error` | Missing or unsupported `anthropic-version` header, `text` exceeds 65,536 characters, or the routine is paused (see [Edit and control routines](https://code.claude.com/docs/en/routines#edit-and-control-routines)). |
| 401 | `authentication_error` | No bearer token in the `Authorization` header, or the token does not match this routine. |
| 403 | `permission_error` | The account or organization does not have access to this endpoint. |
| 404 | `not_found_error` | The routine does not exist. |
| 429 | `rate_limit_error` | An hourly fire limit for the routine or the account has been reached. The response includes a `Retry-After` header indicating when the window resets. |
| 500 | `api_error` | An unexpected server error. Retry with exponential backoff; if the error persists, contact support with the request ID. |
| 503 | `overloaded_error` | The service is temporarily overloaded. Retry after a short delay. The Claude Platform returns 529 for this error type; this endpoint returns 503. |
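
The table separates errors worth retrying (429, 500, 503) from errors that need a fix on the caller's side. A minimal sketch of that policy follows. The name `retry_delay` and every delay value are illustrative. The sketch uses `Retry-After` when it holds a whole number of seconds and falls back to a fixed delay otherwise (HTTP also allows a date in that header).

```python
from typing import Optional


def retry_delay(
    status: int, attempt: int, retry_after: Optional[str] = None
) -> Optional[float]:
    """Hypothetical policy: seconds to wait before retrying, or None to stop.

    `attempt` counts earlier failed attempts, starting at 0.
    """
    if status == 429:
        # Use Retry-After when it holds seconds; fall back to 60 s otherwise.
        if retry_after is not None and retry_after.strip().isdigit():
            return float(retry_after)
        return 60.0
    if status == 500:
        # Exponential backoff (1, 2, 4, ... seconds) with an assumed 60 s cap.
        return float(min(2**attempt, 60))
    if status == 503:
        return 5.0  # Assumed value for "a short delay".
    # 400, 401, 403, and 404 will not succeed until the request or setup changes.
    return None
```

In practice you would also cap the number of attempts and add random jitter so that many callers do not retry at the same moment.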

## Authentication

The bearer token is scoped to a single routine. A compromised token can trigger only that routine; it grants no read access, no access to other routines, and no access to account data.

Generate and revoke tokens from the routine’s API trigger settings at [claude.ai/code/routines](https://claude.ai/code/routines). There is no public API for token management. Generating a new token revokes the previous one.

## Idempotency

Each successful request creates a new session, and there is no idempotency key. If a webhook caller retries a request that already succeeded, the endpoint creates a duplicate session.
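
Deduplication therefore has to happen in the caller. One possible approach, sketched below, remembers the response for each event key (for example, an alert ID) and reuses it when the same event arrives again. The class `FireOnce` and the injected `fire` callable are hypothetical, and the sketch assumes each event carries a stable unique key.

```python
import threading
from typing import Callable


class FireOnce:
    """Hypothetical wrapper: reuse the first successful response per event key."""

    def __init__(self, fire: Callable[[str], dict]) -> None:
        self._fire = fire  # Assumed: sends the request and returns the response.
        self._responses = {}
        self._lock = threading.Lock()

    def __call__(self, event_key: str, text: str) -> dict:
        # The lock serializes calls so concurrent duplicates cannot both fire.
        with self._lock:
            if event_key not in self._responses:
                # If fire raises, nothing is recorded and the event can be retried.
                self._responses[event_key] = self._fire(text)
            return self._responses[event_key]
```

The record lives in memory, so multiple processes would need a shared store. The wrapper also cannot detect a session that was created when the response was lost, such as after a client timeout.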

## Rate limits

Two hourly limits apply. Each routine accepts up to 30 fires per hour, shared across API fires, the **Run now** button in the web UI, and one-shot re-arms. Each account can make up to 100 API fires per hour across all routines. When either limit is reached, the endpoint returns `429 rate_limit_error` with a `Retry-After` header. The resulting sessions draw down the same Claude Code subscription usage as interactive sessions.
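
A caller that handles bursts of events may want to track both limits locally and hold back requests that would likely be rejected. The sketch below counts its own fires over a rolling one-hour window, which may differ from how the server counts. The class `FireBudget` is hypothetical.

```python
import time
from collections import defaultdict, deque

WINDOW_SECONDS = 3600  # Length of this counter's rolling window.
ROUTINE_LIMIT = 30
ACCOUNT_LIMIT = 100


class FireBudget:
    """Hypothetical sliding-window counter for this caller's own API fires."""

    def __init__(self, clock=time.monotonic) -> None:
        self._clock = clock
        self._account = deque()  # Timestamps of all fires.
        self._routines = defaultdict(deque)  # Timestamps per routine ID.

    def try_acquire(self, routine_id: str) -> bool:
        """Record a fire and return True, or return False if a limit is reached."""
        now = self._clock()
        routine = self._routines[routine_id]
        # Drop timestamps that have aged out of the window.
        for fires in (routine, self._account):
            while fires and now - fires[0] >= WINDOW_SECONDS:
                fires.popleft()
        if len(routine) >= ROUTINE_LIMIT or len(self._account) >= ACCOUNT_LIMIT:
            return False
        routine.append(now)
        self._account.append(now)
        return True
```

A local counter cannot see **Run now** clicks, re-arms, or other callers, so the `429` response and its `Retry-After` header remain the source of truth.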

To learn how routine usage interacts with subscription limits and extra usage billing, see [Usage and limits](https://code.claude.com/docs/en/routines#usage-and-limits) in the Claude Code documentation.

## SDK support

This endpoint is not available in the client SDKs. Its token model differs from Claude Platform authentication, and typical callers such as CI jobs and alerting webhooks send the request directly.

## See also

* [Automate work with routines](https://code.claude.com/docs/en/routines) in the Claude Code documentation
* [Claude API errors](https://platform.claude.com/docs/en/api/errors)
